# iMessage — Access & Delivery

This channel reads your Messages database (`~/Library/Messages/chat.db`) directly, so every text to this Mac, from any contact and in any chat, reaches the access gate. The gate decides which conversations the assistant sees.

Texting yourself always works. **Self-chat bypasses the gate** with no setup: the server learns your own addresses at boot and lets them through unconditionally. For other senders, the default policy is **`allowlist`**: nothing passes until you add the handle with `/imessage:access allow <address>`.

All state lives in `~/.claude/channels/imessage/access.json`. The `/imessage:access` skill commands edit this file; the server re-reads it on every inbound message, so changes take effect without a restart. Set `IMESSAGE_ACCESS_MODE=static` to pin the config to what was on disk at boot.
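The difference between the two loading modes can be sketched as follows. This is a minimal illustration, not the server's code: `AccessStore` and its methods are hypothetical names, and it assumes the file holds plain JSON.

```python
import json
import os
from pathlib import Path

ACCESS_PATH = "~/.claude/channels/imessage/access.json"


class AccessStore:
    """Hypothetical helper: live reload by default, boot snapshot in static mode."""

    def __init__(self, path=ACCESS_PATH, env=os.environ):
        self.path = Path(path).expanduser()
        static = env.get("IMESSAGE_ACCESS_MODE") == "static"
        # Static mode reads the file once, here; live mode keeps no snapshot.
        self._snapshot = self._read() if static else None

    def _read(self):
        try:
            # Assumption: the file is plain JSON.
            return json.loads(self.path.read_text(encoding="utf-8"))
        except FileNotFoundError:
            # A missing file means allowlist policy with empty lists.
            return {"dmPolicy": "allowlist", "allowFrom": [], "groups": {}}

    def current(self):
        """Return the config to apply to one inbound message."""
        return self._snapshot if self._snapshot is not None else self._read()
```

Calling `current()` once per inbound message picks up edits immediately in live mode and ignores them in static mode.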

## At a glance

| Item | Value |
| --- | --- |
| Default policy | `allowlist` |
| Self-chat | Bypasses the gate; no config needed |
| Sender ID | Handle address: `+15551234567` or `someone@icloud.com` |
| Group key | Chat GUID: `iMessage;+;chat…` |
| Mention quirk | Regex only; iMessage has no structured @mentions |
| Config file | `~/.claude/channels/imessage/access.json` |

## Self-chat

Open Messages on any device signed into your Apple ID, start a conversation with yourself, and text. It reaches the assistant.

The server identifies your addresses at boot by reading `message.account` and `chat.last_addressed_handle` from `chat.db`. Messages from those addresses skip the gate entirely. Your input and the server's own replies both appear in `chat.db` as from-me, so the server keeps a 15-second window of the text it recently sent and matches incoming rows against it to tell them apart.
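A rough sketch of both steps, address discovery and echo matching. `own_addresses` and `EchoWindow` are hypothetical names.

```python
import sqlite3
import time
from collections import deque

ECHO_WINDOW_SECONDS = 15


def own_addresses(db: sqlite3.Connection) -> set:
    """Hypothetical helper: collect this account's addresses from chat.db."""
    rows = db.execute(
        "SELECT account FROM message "
        "UNION SELECT last_addressed_handle FROM chat"
    )
    return {value for (value,) in rows if value}


class EchoWindow:
    """Hypothetical helper: remembers recent replies so they are not read back as input."""

    def __init__(self, clock=time.monotonic):
        self._clock = clock
        self._sent = deque()  # (timestamp, text) pairs, oldest first

    def record(self, text):
        self._sent.append((self._clock(), text))

    def is_echo(self, text):
        # Expire entries older than the window.
        cutoff = self._clock() - ECHO_WINDOW_SECONDS
        while self._sent and self._sent[0][0] < cutoff:
            self._sent.popleft()
        for entry in self._sent:
            if entry[1] == text:
                return True
        return False
```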

## DM policies

`dmPolicy` controls how the server handles direct messages from senders who are neither you nor on the allowlist. The exception is `disabled`, which drops allowlisted senders as well.

| Policy | Behavior |
| --- | --- |
| `allowlist` (default) | Drop silently. Safe default for a personal account. |
| `pairing` | Reply with a pairing code and drop the message. Every non-allowlisted contact who texts this Mac receives one; use this only if very few people have the number. |
| `disabled` | Drop everything except self-chat, which always bypasses the gate. |

```
/imessage:access policy pairing
```
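The policy table reads as an ordered series of checks. A minimal sketch, where `gate_dm` and the action strings are hypothetical, and the pairing code is six characters like the `a4f91c` example in the skill reference:

```python
import secrets


def gate_dm(sender, access, own_addresses):
    """Hypothetical helper: return (action, pairing_code) for one direct message."""
    if sender in own_addresses:
        return "deliver", None  # Self-chat bypasses every policy.

    policy = access.get("dmPolicy", "allowlist")
    if policy == "disabled":
        return "drop", None  # Checked before the allowlist: nothing else passes.
    if sender in access.get("allowFrom", []):
        return "deliver", None
    if policy == "pairing":
        # Codes are six characters. The message itself is still dropped.
        return "pair", secrets.token_hex(3)
    return "drop", None  # allowlist policy: drop silently.
```

The order matters: self-chat is checked before `disabled`, and `disabled` before the allowlist.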

## Handle addresses

iMessage identifies senders by **handle addresses**: either a phone number in international format (`+`, country code, then the number) or an Apple ID email. The address corresponds to what appears at the top of the conversation in Messages.app.

| Contact shown as | Handle address |
| --- | --- |
| Phone number | `+15551234567` (keep the `+`, no spaces or dashes) |
| Email | `someone@icloud.com` |

If the exact form is unclear, check the `chat_messages` tool output or (under `pairing` policy) the pending entry in `access.json`.

```
/imessage:access allow +15551234567
/imessage:access allow friend@icloud.com
/imessage:access remove +15551234567
```
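If you copy a number out of Contacts or Messages.app, it usually carries display formatting. A small sketch of reducing it to the handle form in the table; `to_handle` is a hypothetical helper, and the set of separators it strips is an assumption.

```python
import re


def to_handle(shown):
    """Hypothetical helper: convert a displayed contact into a handle address."""
    shown = shown.strip()
    if "@" in shown:
        return shown  # Email handles are passed through unchanged.
    # Assumption: whitespace, parentheses, dots, and dashes are display formatting.
    compact = re.sub(r"[\s().-]", "", shown)
    if not re.fullmatch(r"\+\d+", compact):
        raise ValueError(f"expected + and a country code: {shown!r}")
    return compact


print(to_handle("+1 (555) 123-4567"))  # +15551234567
```

It rejects numbers without a leading `+` instead of guessing the country code.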

## Groups

Groups are off by default. Opt each one in individually, keyed on the chat GUID.

Chat GUIDs look like `iMessage;+;chat123456789012345678`. They're not exposed in Messages.app; get them from the `chat_id` field in `chat_messages` tool output or from the server's stderr log when it drops a group message.

```
/imessage:access group add "iMessage;+;chat123456789012345678"
```

Quote the GUID; the semicolons are shell metacharacters.
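To see why, here is how a shell-style tokenizer treats the GUID with and without quotes. This sketch uses Python's `shlex` (3.8 or later) as a stand-in for a POSIX shell; `shell_tokens` is a hypothetical helper.

```python
import shlex


def shell_tokens(line):
    """Hypothetical helper: split a line roughly as a POSIX shell would."""
    # punctuation_chars=True makes operators such as ";" separate tokens.
    lexer = shlex.shlex(line, posix=True, punctuation_chars=True)
    lexer.whitespace_split = True
    return list(lexer)


guid = "iMessage;+;chat123456789012345678"
unquoted = shell_tokens(guid)         # split apart at each semicolon
quoted = shell_tokens(f'"{guid}"')    # kept as a single argument
print(unquoted)
print(quoted)
```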

iMessage has **no structured @mentions**. The `@Name` highlight in group chats is purely presentational; nothing in `chat.db` marks it as a mention. With the default `requireMention: true`, the only trigger is a `mentionPatterns` regex match. Set at least one pattern before opting a group in, or no message will ever match.

```
/imessage:access set mentionPatterns '["^claude\\b", "@assistant"]'
```
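The value is a JSON array, so `\\b` decodes to the regex word boundary `\b`. A quick way to try patterns before saving them, assuming a match anywhere in the text counts and that Python's `re` agrees with the server's regex engine for simple patterns like these (`is_mention` is a hypothetical name):

```python
import json
import re

# Same value as the command above; JSON decoding turns "\\b" into "\b".
patterns = json.loads(r'["^claude\\b", "@assistant"]')


def is_mention(text, patterns):
    """Hypothetical helper: True if any pattern matches, ignoring case."""
    # Assumption: unanchored search, so patterns without ^ match anywhere.
    return any(re.search(p, text, re.IGNORECASE) for p in patterns)


print(is_mention("Claude, what time is it?", patterns))  # True
print(is_mention("claudette is running late", patterns))  # False: \b fails
print(is_mention("ask claude later", patterns))  # False: ^ needs the start
print(is_mention("ping @Assistant", patterns))  # True
print(is_mention("Claude, hello", []))  # False: no patterns, no match
```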

When running `group add`, pass `--no-mention` to process every message in the group, or `--allow addr1,addr2` to restrict which members can trigger the assistant.

```
/imessage:access group add "iMessage;+;chat123456789012345678" --no-mention
/imessage:access group add "iMessage;+;chat123456789012345678" --allow +15551234567,friend@icloud.com
/imessage:access group rm "iMessage;+;chat123456789012345678"
```
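Taken together, the group rules can be sketched as three checks: opt-in, member restriction, then mention. `gate_group` is a hypothetical name, the sketch covers senders other than you, and mapping `--no-mention` to `requireMention: false` and `--allow` to the group's `allowFrom` is assumed from the config fields.

```python
import re


def gate_group(chat_guid, sender, text, access):
    """Hypothetical helper: True if a group message should reach the assistant."""
    group = access.get("groups", {}).get(chat_guid)
    if group is None:
        return False  # Groups are off until opted in.

    # Assumption: --allow populates this list. Empty means any member.
    allowed = group.get("allowFrom", [])
    if allowed and sender not in allowed:
        return False

    # Assumption: --no-mention stores requireMention as false.
    if not group.get("requireMention", True):
        return True

    patterns = access.get("mentionPatterns", [])
    return any(re.search(p, text, re.IGNORECASE) for p in patterns)
```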

## Delivery

AppleScript can send messages but cannot tapback, edit, or thread-reply; those require private APIs. Delivery config is correspondingly limited. Set each key with `/imessage:access set <key> <value>`.

**`textChunkLimit`** sets the length above which an outgoing message is split. iMessage has no length cap; chunking is for readability. Defaults to 10000.

**`chunkMode`** chooses the split strategy: `length` cuts exactly at the limit; `newline` prefers paragraph boundaries.

There is no `ackReaction` or `replyToMode` on this channel.

## Skill reference

| Command | Effect |
| --- | --- |
| `/imessage:access` | Print current state: policy, allowlist, pending pairings, enabled groups. |
| `/imessage:access pair a4f91c` | Approve a pending code (relevant only under `pairing` policy). |
| `/imessage:access deny a4f91c` | Discard a pending code. |
| `/imessage:access allow +15551234567` | Add a handle to the allowlist. The primary entry point under the default `allowlist` policy. |
| `/imessage:access remove +15551234567` | Remove a handle from the allowlist. |
| `/imessage:access policy pairing` | Set `dmPolicy`. Values: `pairing`, `allowlist`, `disabled`. |
| `/imessage:access group add "iMessage;+;chat…"` | Enable a group. Quote the GUID. Flags: `--no-mention`, `--allow a,b`. |
| `/imessage:access group rm "iMessage;+;chat…"` | Disable a group. |
| `/imessage:access set textChunkLimit 5000` | Set a config key: `textChunkLimit`, `chunkMode`, `mentionPatterns`. |

## Config file

The config lives at `~/.claude/channels/imessage/access.json`. A missing file is equivalent to the `allowlist` policy with empty lists: only self-chat passes.

```jsonc
{
  // Handling for texts from senders not in allowFrom.
  // Defaults to allowlist since this reads your personal chat.db.
  // Self-chat bypasses regardless.
  "dmPolicy": "allowlist",

  // Handle addresses allowed to reach the assistant.
  "allowFrom": ["+15551234567", "friend@icloud.com"],

  // Group chats the assistant participates in. Empty object = DM-only.
  "groups": {
    "iMessage;+;chat123456789012345678": {
      // true: respond only on mentionPatterns match.
      // iMessage has no structured @mentions; regex is the only trigger.
      "requireMention": true,
      // Restrict triggers to these senders. Empty = any member (subject to requireMention).
      "allowFrom": []
    }
  },

  // Case-insensitive regexes that count as a mention.
  // Required for groups with requireMention, since there are no structured mentions.
  "mentionPatterns": ["^claude\\b", "@assistant"],

  // Split threshold. No length cap; this is about readability.
  "textChunkLimit": 10000,

  // length = cut at limit. newline = prefer paragraph boundaries.
  "chunkMode": "newline"
}
```
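If you edit the file by hand, a short check can catch the pitfalls described on this page. This sketch is not part of the plugin: `lint_access` and its messages are hypothetical, and it assumes plain JSON on disk (Python's `json` rejects the comments shown above).

```python
import json
import re

POLICIES = {"pairing", "allowlist", "disabled"}
CHUNK_MODES = {"length", "newline"}


def lint_access(raw):
    """Hypothetical helper: return a list of problems found in access.json text."""
    access = json.loads(raw)  # Assumption: plain JSON, no comments.
    problems = []

    if access.get("dmPolicy", "allowlist") not in POLICIES:
        problems.append("unknown dmPolicy")
    if "chunkMode" in access and access["chunkMode"] not in CHUNK_MODES:
        problems.append("unknown chunkMode")

    # Handles must be an email or "+" followed by digits only.
    for handle in access.get("allowFrom", []):
        if "@" not in handle and not re.fullmatch(r"\+\d+", handle):
            problems.append(f"malformed handle: {handle}")

    # A group that requires a mention can never trigger without a pattern.
    if not access.get("mentionPatterns"):
        for guid, group in access.get("groups", {}).items():
            if group.get("requireMention", True):
                problems.append(f"no mentionPatterns for group: {guid}")

    return problems
```

An empty list means none of these checks failed; it does not prove the server will accept the file.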
