# iMessage

Connect iMessage to your Claude Code assistant. Reads `~/Library/Messages/chat.db` directly for history, search, and new-message detection; sends via AppleScript to Messages.app. No external server, no background process to keep alive.

macOS only.

## Quick setup

> By default, only texts you send to yourself get through. Other senders are dropped silently (no auto-reply) until you allowlist them. See [ACCESS.md](./ACCESS.md) for groups and multi-user setups.

**1. Grant Full Disk Access.**

`chat.db` is protected by macOS TCC (Transparency, Consent, and Control). The first time the server reads it, macOS asks whether your terminal can access Messages. Click **Allow**. The prompt names whichever app launched bun (Terminal.app, iTerm, Ghostty, your IDE).

If you click **Don't Allow**, or the prompt never appears, grant access manually: **System Settings → Privacy & Security → Full Disk Access** → add your terminal, then quit and reopen it. Without this permission, the server exits immediately with `authorization denied`.
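
To check the permission before involving the plugin, try reading the file from the same terminal. This is a minimal sketch: `can_read_chat_db` is a hypothetical helper (not part of the plugin) that reads only the SQLite file header, on the assumption that a blocked terminal can't read any bytes of the file.

```sh
# Hypothetical helper: succeeds only if the file's header is readable.
can_read_chat_db() {
  db="${1:-$HOME/Library/Messages/chat.db}"
  # Every SQLite 3 database starts with these 15 ASCII characters.
  header=$(head -c 15 "$db" 2>/dev/null)
  [ "$header" = "SQLite format 3" ]
}

if can_read_chat_db; then
  echo "chat.db is readable"
else
  echo "chat.db is not readable: check Full Disk Access"
fi
```

Run it in the app you launch `claude` from, since the permission is granted per app.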

**2. Install the plugin.**

This is a Claude Code command, so run `claude` to start a session first. No env vars are required.

```
/plugin install imessage@claude-plugins-official
```

**3. Relaunch with the channel flag.**

The server won't connect without this flag. Exit your session and start a new one:

```sh
claude --channels plugin:imessage@claude-plugins-official
```

To confirm the plugin loaded, check that `/imessage:configure` tab-completes.

**4. Text yourself.**

Send yourself an iMessage from any device. It reaches the assistant with no further setup because self-chat bypasses access control.

> The first outbound reply triggers an **Automation** permission prompt ("Terminal wants to control Messages"). Click OK.

**5. Decide who else gets in.**

Nobody else's texts reach the assistant until you add their handle:

```
/imessage:access allow +15551234567
```

Handles are phone numbers (`+15551234567`) or Apple ID emails (`them@icloud.com`). If you're not sure what you want, ask Claude to review your setup.
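
If you don't know how a contact's handle is stored, one option is to look it up in `chat.db`. This is a sketch, assuming the `sqlite3` CLI is available and that handles live in the `id` column of a `handle` table (Apple doesn't document the schema, so it may vary). `CHAT_DB` and `suggest_allow` are hypothetical names.

```sh
CHAT_DB="${CHAT_DB:-$HOME/Library/Messages/chat.db}"

# Hypothetical helper: print an allow command for each handle containing $1.
# Assumed schema: handle(id).
suggest_allow() {
  sqlite3 -readonly "$CHAT_DB" 'SELECT DISTINCT id FROM handle;' |
    grep -F -- "$1" |
    sed 's|^|/imessage:access allow |'
}
```

For example, `suggest_allow 4567` lists every stored handle containing those digits, ready to paste into your session.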

## How it works

| Area | Mechanism |
| --- | --- |
| **Inbound** | Polls `chat.db` once a second for `ROWID > watermark`. The watermark initializes to `MAX(ROWID)` at boot, so old messages aren't replayed on restart. |
| **Outbound** | `osascript` with `tell application "Messages" to send …`. Text and chat GUID are passed through argv rather than spliced into the script, so quotes and backslashes need no escaping. |
| **History & search** | Direct SQLite queries against `chat.db`. Covers full history, not just messages since the server started. |
| **Attachments** | `chat.db` stores absolute filesystem paths. Every inbound image in a message is surfaced to the assistant as a local path it can `Read` (`image_path`, `image_path_2`, …). Outbound attachments send as separate messages after the text. |
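
The **Inbound** watermark loop can be sketched as follows. This isn't the plugin's source: it assumes the `sqlite3` CLI and a table named `message`, and `CHAT_DB`, `max_rowid`, `poll_once`, and `watch_messages` are hypothetical names.

```sh
CHAT_DB="${CHAT_DB:-$HOME/Library/Messages/chat.db}"

# Hypothetical helper: highest ROWID right now (0 if the table is empty).
# Assumed schema: a table named "message".
max_rowid() {
  sqlite3 -readonly "$CHAT_DB" 'SELECT COALESCE(MAX(ROWID), 0) FROM message;'
}

# Hypothetical helper: report rows newer than the watermark and advance it.
poll_once() {
  query="SELECT ROWID FROM message WHERE ROWID > $watermark ORDER BY ROWID;"
  for id in $(sqlite3 -readonly "$CHAT_DB" "$query"); do
    echo "new message ROWID=$id"
    watermark=$id   # only move past rows that were actually handled
  done
}

# Hypothetical entry point: start at the current tip, then poll every second.
watch_messages() {
  watermark=$(max_rowid)
  while :; do
    poll_once
    sleep 1
  done
}
```

Advancing the watermark to the last row handled, rather than re-querying `MAX(ROWID)`, avoids skipping a message that lands between two queries. Starting at the tip also means anything received while the loop was stopped is not delivered as new.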
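
The **Outbound** argv approach might look roughly like this. It is a sketch, not the plugin's exact script: `send_text` is a hypothetical name, and addressing the chat with `chat id` is an assumption about the Messages scripting dictionary.

```sh
# Hypothetical helper: send_text CHAT_GUID TEXT
send_text() {
  # "-" makes osascript read the script from stdin; later arguments become argv.
  # The quoted heredoc keeps the script constant, whatever the message contains.
  # Assumption: Messages accepts a chat GUID via "chat id".
  osascript - "$1" "$2" <<'EOF'
on run argv
  set chatGuid to item 1 of argv
  set messageText to item 2 of argv
  tell application "Messages" to send messageText to chat id chatGuid
end run
EOF
}
```

A call such as `send_text "$chat_guid" 'She said "hi"'` hands the text to AppleScript as data, so it can't terminate a string literal or inject script.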

## Environment variables

| Variable | Default | Effect |
| --- | --- | --- |
| `IMESSAGE_APPEND_SIGNATURE` | `true` | Appends `\nSent by Claude` to outbound messages. Set to `false` to disable. |
| `IMESSAGE_ALLOW_SMS` | `false` | Accept inbound SMS/RCS in addition to iMessage. **Off by default because SMS sender IDs are spoofable**: a forged SMS from your own number would look like self-chat and bypass access control. Only enable it if you understand the risk. |
| `IMESSAGE_ACCESS_MODE` | unset | Set to `static` to disable runtime pairing and read `access.json` only. |
| `IMESSAGE_STATE_DIR` | `~/.claude/channels/imessage` | Override where `access.json` and pairing state live. |
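
One way to set these is on the launch command itself. A minimal sketch, assuming the server inherits the environment of the `claude` process that starts it; `claude_imessage` is a hypothetical wrapper name.

```sh
# Hypothetical wrapper: no signature, and access rules come from access.json only.
# Assumption: the plugin's server inherits these variables from claude.
claude_imessage() {
  IMESSAGE_APPEND_SIGNATURE=false \
  IMESSAGE_ACCESS_MODE=static \
    claude --channels plugin:imessage@claude-plugins-official
}
```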

## Access control

See **[ACCESS.md](./ACCESS.md)** for DM policies, groups, self-chat, delivery config, skill commands, and the `access.json` schema.

Quick reference: IDs are **handle addresses** (`+15551234567` or `someone@icloud.com`). The default policy is `allowlist`, because the plugin reads your personal `chat.db`. Self-chat always bypasses the gate.
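
For direct messages under the default policy, the rules amount to roughly the following. This is a simplified sketch rather than the plugin's code: `admit`, `SELF_HANDLE`, `ALLOWLIST`, the sample handles, and the service label `iMessage` are assumptions, and groups and pairing are left out.

```sh
# Hypothetical configuration values.
SELF_HANDLE="me@icloud.com"
ALLOWLIST="+15551234567 someone@icloud.com"

# Hypothetical gate: admit SERVICE SENDER (exit 0 = deliver, 1 = drop silently).
admit() {
  service=$1
  sender=$2

  # Reject non-iMessage services first: their sender IDs can be forged.
  if [ "$service" != "iMessage" ] && [ "${IMESSAGE_ALLOW_SMS:-false}" != "true" ]; then
    return 1
  fi

  # Self-chat bypasses the allowlist.
  if [ "$sender" = "$SELF_HANDLE" ]; then
    return 0
  fi

  # Everyone else needs an exact match in the space-separated allowlist.
  case " $ALLOWLIST " in
    *" $sender "*) return 0 ;;
    *) return 1 ;;
  esac
}
```

The order matters: if the self-chat check ran before the service check, a spoofed SMS carrying your own handle would be admitted.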

## Tools exposed to the assistant

| Tool | Purpose |
| --- | --- |
| `reply` | Send to a chat. Takes `chat_id` and `text`, plus optional `files` (absolute paths). Long text is split into chunks automatically; files send as separate messages. |
| `chat_messages` | Fetch recent history as conversation threads. Each thread is labelled **DM** or **Group** with its participant list, followed by timestamped messages (oldest first). Omit `chat_guid` to see every allowlisted chat at once, or pass one to drill in. Defaults to 100 messages per chat. Reads `chat.db` directly, so the full native history is available. |
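
To see roughly what a "latest 100, oldest first" lookup involves, here is a sketch against `chat.db`. It is not the tool's actual query: the table and column names (`message`, `chat`, `chat_message_join`, `handle`) and the timestamp format (nanoseconds since 2001-01-01) are assumptions about an undocumented schema, and `CHAT_DB` and `recent_history` are hypothetical names.

```sh
CHAT_DB="${CHAT_DB:-$HOME/Library/Messages/chat.db}"

# Hypothetical helper: recent_history CHAT_GUID [LIMIT]
recent_history() {
  # Double any single quotes so the GUID is a valid SQL string literal.
  guid=$(printf '%s' "$1" | sed "s/'/''/g")
  limit=${2:-100}

  # Assumed schema. 978307200 shifts the 2001-01-01 epoch to the Unix epoch.
  sqlite3 -readonly "$CHAT_DB" "
    SELECT datetime(ts / 1000000000 + 978307200, 'unixepoch', 'localtime'),
           sender, body
    FROM (
      SELECT m.date AS ts,
             CASE WHEN m.is_from_me = 1 THEN 'me' ELSE h.id END AS sender,
             m.text AS body
      FROM message m
      JOIN chat_message_join j ON j.message_id = m.ROWID
      JOIN chat c ON c.ROWID = j.chat_id
      LEFT JOIN handle h ON h.ROWID = m.handle_id
      WHERE c.guid = '$guid'
      ORDER BY m.date DESC
      LIMIT $limit
    )
    ORDER BY ts ASC;"
}
```

The inner query picks the newest rows and the outer one flips them into reading order; a single ascending sort with `LIMIT` would return the oldest rows in the chat instead.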

## What you don't get

AppleScript can send messages, but it can't send tapbacks, edit messages, or reply in threads; those require Apple's private API. If you need them, look at [BlueBubbles](https://bluebubbles.app) (its private API features require disabling SIP).
