---
name: configure
description: Check iMessage channel setup and review access policy. Use when the user asks to configure iMessage, asks "how do I set this up" or "who can reach me," or wants to know why texts aren't reaching the assistant.
user-invocable: true
allowed-tools:
  - Read
  - Bash(ls *)
---

# /imessage:configure — iMessage Channel Setup

There's no token to save: the iMessage channel server reads
`~/Library/Messages/chat.db` directly. This skill checks whether that file is
accessible and walks the user through the access policy.

Arguments passed: `$ARGUMENTS` (unused — this skill only shows status)

---

## Status and guidance

Read state and give the user a complete picture:

1. **Full Disk Access** — run `ls ~/Library/Messages/chat.db`. If it fails
   with "Operation not permitted", Full Disk Access (FDA) isn't granted.
   Say: *"Grant Full Disk
   Access to your terminal (or IDE if that's where Claude Code runs): System
   Settings → Privacy & Security → Full Disk Access. The server can't read
   chat.db without it."*

2. **Access** — read `~/.claude/channels/imessage/access.json` (missing file
   means the defaults apply: `dmPolicy: "allowlist"`, empty allowlist). Show:
   - DM policy and what it means in one line
   - Allowed senders: count, and list the handles
   - Pending pairings: count, with codes if any (only if policy is `pairing`)

3. **What next** — end with a concrete next step based on state:
   - FDA not granted → the FDA instructions above
   - FDA granted, policy is allowlist → *"Text yourself from any device
     signed into your Apple ID — self-chat always bypasses the gate. To let
     someone else through: `/imessage:access allow +15551234567`."*
   - FDA granted, someone allowed → *"Ready. Self-chat works; {N} other
     sender(s) allowed."*
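
The three steps can be sketched as code to make the branch order explicit.
This is illustration only, not something the skill runs (it is limited to
`Read` and `ls`). The sketch opens `chat.db` instead of calling `ls`. The
function names are the sketch's own, and
the `pairing` and `disabled` branches are inferred from the allowlist section.

```python
import json
from pathlib import Path

CHAT_DB = Path.home() / "Library/Messages/chat.db"
ACCESS_JSON = Path.home() / ".claude/channels/imessage/access.json"


def has_full_disk_access(db=CHAT_DB):
    """Hypothetical stand-in for the `ls` check: try to open the file."""
    try:
        with open(db, "rb"):
            return True
    except PermissionError:
        # "Operation not permitted" (EPERM) is raised as PermissionError.
        # Other failures, such as a missing file, propagate to the caller.
        return False


def load_access(path=ACCESS_JSON):
    """Read access.json, filling in defaults for a missing file or key."""
    defaults = {"dmPolicy": "allowlist", "allowFrom": [], "pending": {}}
    try:
        return {**defaults, **json.loads(Path(path).read_text())}
    except FileNotFoundError:
        return defaults


def next_step(fda_granted, access):
    """Pick one concrete next step; earlier checks take priority."""
    if not fda_granted:
        return "Grant Full Disk Access to your terminal or IDE."
    if access["dmPolicy"] == "pairing":
        return "Your policy is `pairing`. Switch back to `allowlist`?"
    if access["dmPolicy"] == "disabled":
        # Assumption: hypothetical wording for the `disabled` state.
        return "Only self-chat gets through while the policy is `disabled`."
    count = len(access["allowFrom"])
    if count:
        return f"Ready. Self-chat works; {count} other sender(s) allowed."
    return "Text yourself from any device signed into your Apple ID."
```

FDA is checked first because no policy matters until the server can read
`chat.db`.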

---

## Build the allowlist — don't pair

iMessage reads your **personal** `chat.db`. You already know the phone
numbers and emails of people you'd allow — there's no ID-capture problem to
solve. Pairing has no upside here and a clear downside: every contact who
texts this Mac gets an unsolicited auto-reply.

Drive the conversation this way:

1. Read the allowlist. Tell the user who's in it (self-chat always works
   regardless).
2. Ask: *"Besides yourself, who should be able to text you through this?"*
3. **"Nobody, just me"** → done. The default `allowlist` with an empty list
   is correct. Self-chat bypasses the gate.
4. **"My partner / a friend / a couple people"** → ask for each handle
   (phone like `+15551234567` or email like `them@icloud.com`) and offer to
   run `/imessage:access allow <handle>` for each. Stay on `allowlist`.
5. **Current policy is `pairing`** → flag it immediately: *"Your policy is
   `pairing`, which auto-replies a code to every contact who texts this Mac.
   Switch back to `allowlist`?"* and offer
   `/imessage:access policy allowlist`. Don't wait to be asked.
6. **User asks for `pairing`** → push back. Explain that it auto-replies to
   everyone who texts this Mac. If they insist and confirm this is a
   dedicated line with few contacts, fine, but treat it as a one-off, not a
   recommendation.
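
A minimal sketch of how steps 3 to 5 map to the commands you offer. The
helper and its parameter names are hypothetical, and skipping handles that
are already allowed is an assumption; only the two command strings come from
the steps above.

```python
def commands_to_offer(policy, allowed, requested):
    """Hypothetical helper: list the commands to offer, without running any."""
    commands = []
    if policy == "pairing":
        # Step 5: offer the switch first, even if nobody asked about it.
        commands.append("/imessage:access policy allowlist")
    # dict.fromkeys drops repeated handles while keeping their order.
    for handle in dict.fromkeys(requested):
        # Assumption: handles already on the allowlist need no new command.
        if handle not in allowed:
            commands.append(f"/imessage:access allow {handle}")
    return commands


# "Nobody, just me" on the default policy: nothing to offer.
print(commands_to_offer("allowlist", [], []))  # → []
```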

A handle is a phone number (`+15551234567`) or an email address
(`someone@icloud.com`). The `disabled` policy drops everything except
self-chat.
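
One way to picture how the three policies treat an inbound text, as a sketch
rather than the server's actual gate. The function name, parameters, and
return values are hypothetical. It also assumes that allowed senders are
still delivered under `pairing` and that unknown senders get no reply under
`allowlist`.

```python
def gate(policy, sender, is_self_chat, allowed):
    """Hypothetical gate: decide what happens to one inbound message."""
    if is_self_chat:
        return "deliver"  # self-chat bypasses every policy
    if policy == "disabled":
        return "drop"  # checked before the list, so allowed senders drop too
    if sender in allowed:
        return "deliver"  # assumption: applies under `pairing` as well
    if policy == "pairing":
        return "reply-with-code"  # the unsolicited auto-reply
    return "drop"  # assumption: `allowlist` ignores unknown senders silently


# The same unknown sender under each policy.
for policy in ("allowlist", "pairing", "disabled"):
    print(policy, gate(policy, "someone@icloud.com", False, set()))
```

In this sketch, only `pairing` sends anything back to an unknown sender,
which is the reason to steer users toward `allowlist`.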

---

## Implementation notes

- No `.env` file for this channel. No token. The only OS-level setup is FDA
  plus the one-time Automation prompt when the server first sends (which
  can't be checked from here).
- `access.json` is re-read on every inbound message — policy changes via
  `/imessage:access` take effect immediately, no restart.
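
A minimal sketch of why no restart is needed: when the file is read inside
the per-message path instead of once at startup, the next message sees the
latest policy. `policy_for_message` is a hypothetical name, and a temporary
file stands in for the real `access.json`.

```python
import json
import tempfile
from pathlib import Path


def policy_for_message(path):
    """Hypothetical per-message lookup: always reads from disk, no cache."""
    try:
        return json.loads(path.read_text()).get("dmPolicy", "allowlist")
    except FileNotFoundError:
        return "allowlist"  # a missing file means the default policy


with tempfile.TemporaryDirectory() as tmp:
    access = Path(tmp) / "access.json"  # stand-in for the real file
    access.write_text(json.dumps({"dmPolicy": "pairing"}))
    first = policy_for_message(access)
    # Simulate a policy change made between two inbound messages.
    access.write_text(json.dumps({"dmPolicy": "allowlist"}))
    second = policy_for_message(access)

print(first, second)  # → pairing allowlist
```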
